# BigQuery REST API — Endpoint Reference

All endpoints are rooted at `https://bigquery.googleapis.com/bigquery/v2`. Most are project-scoped: `/projects/{project}/...`. Send these headers (the runtime injects the bearer value, so a placeholder is fine):

```
Authorization: Bearer ${BQ_TOKEN}
Content-Type: application/json      # on any request with a body
```

Official docs: `https://cloud.google.com/bigquery/docs/reference/rest`.
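
A minimal sketch of combining the base URL and headers into a request, using only the Python standard library. The helper `build_request`, the project `my-project`, and the `"placeholder"` fallback token are assumptions for illustration; the request is built but not sent.

```python
import json
import os
import urllib.parse
import urllib.request

BASE = "https://bigquery.googleapis.com/bigquery/v2"


def build_request(method, path, params=None, body=None):
    """Hypothetical helper: assemble (but do not send) one BigQuery REST call."""
    url = BASE + path
    if params:
        url += "?" + urllib.parse.urlencode(params)
    # Assumption: fall back to a placeholder when BQ_TOKEN is not set.
    headers = {"Authorization": "Bearer " + os.environ.get("BQ_TOKEN", "placeholder")}
    data = None
    if body is not None:
        # Content-Type is only needed when there is a body.
        data = json.dumps(body).encode("utf-8")
        headers["Content-Type"] = "application/json"
    return urllib.request.Request(url, data=data, headers=headers, method=method)


# "my-project" is a hypothetical project ID.
req = build_request(
    "POST",
    "/projects/my-project/queries",
    body={"query": "SELECT 1", "useLegacySql": False},
)
```

Passing `req` to `urllib.request.urlopen` would send it.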

## Table of contents

- [Jobs](#jobs)
- [Query job configuration](#query-job-configuration)
- [Other job types](#other-job-types-load--extract--copy)
- [Datasets](#datasets)
- [Tables](#tables)
- [Table data](#table-data)
- [Routines, models, policies](#routines-models-policies)
- [Cross-cutting notes](#cross-cutting-notes)

---

## Jobs

- **`POST /projects/{p}/queries`** — `jobs.query`, sync query. Body: `{"query","useLegacySql":false,"timeoutMs","maxResults","dryRun","parameterMode","queryParameters","defaultDataset":{"projectId","datasetId"},"labels"}`.
- **`GET /projects/{p}/queries/{jobId}`** — `jobs.getQueryResults`, fetch/page results. Params: `location`, `maxResults`, `pageToken`, `startIndex`, `timeoutMs`.
- **`POST /projects/{p}/jobs`** — `jobs.insert`, async submit. Body: `{"configuration":{...},"jobReference":{"projectId","jobId","location"}}`. Supplying `jobId` makes the insert idempotent.
- **`GET /projects/{p}/jobs/{jobId}`** — `jobs.get`, poll status. Param: `location`. Returns `status.state` (`PENDING`/`RUNNING`/`DONE`), `status.errorResult`, `status.errors[]`, `statistics`.
- **`POST /projects/{p}/jobs/{jobId}/cancel`** — `jobs.cancel`. Param: `location`. Best-effort.
- **`DELETE /projects/{p}/jobs/{jobId}/delete`** — `jobs.delete`, remove metadata for a finished job. Param: `location`.
- **`GET /projects/{p}/jobs`** — `jobs.list`. Params: `allUsers`, `maxResults`, `pageToken`, `projection` (`minimal`/`full`), `stateFilter` (`pending`/`running`/`done`), `minCreationTime`, `maxCreationTime`, `parentJobId`.
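
`DONE` means finished, not succeeded: a failed job is `DONE` with `status.errorResult` set, while `status.errors[]` can hold non-fatal entries. A minimal polling sketch, assuming a hypothetical `get_job` callable that performs `jobs.get` and returns the parsed JSON; the backoff values and canned responses are also assumptions.

```python
import time


class JobFailed(Exception):
    """Hypothetical error type for a job that finished with errorResult."""


def wait_for_job(get_job, delay=1.0, max_delay=30.0, sleep=time.sleep):
    """Poll until status.state is DONE; return the job or raise JobFailed."""
    while True:
        job = get_job()
        status = job["status"]
        if status["state"] == "DONE":
            # errorResult, not errors[], marks the job as failed.
            if "errorResult" in status:
                raise JobFailed(status["errorResult"].get("message", "unknown error"))
            return job
        sleep(delay)
        delay = min(delay * 2, max_delay)  # assumed exponential backoff with a cap


# Canned responses stand in for real jobs.get calls; sleeps are recorded, not slept.
responses = iter([{"status": {"state": s}} for s in ("PENDING", "RUNNING", "DONE")])
waits = []
finished = wait_for_job(lambda: next(responses), sleep=waits.append)
```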

`statistics.query` on a finished query job carries `totalBytesProcessed`, `totalBytesBilled`,
`cacheHit`, `totalSlotMs`, `numDmlAffectedRows`, and a `queryPlan` stage breakdown.
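
The 64-bit counters arrive as JSON strings, so they need converting before any arithmetic. A small sketch, assuming a hypothetical `summarize` helper and made-up sample values:

```python
def summarize(job):
    """Hypothetical helper: turn statistics.query into numeric values."""
    q = job["statistics"]["query"]
    return {
        # int64 fields are strings; treat a missing field as zero.
        "gib_processed": int(q.get("totalBytesProcessed", "0")) / 2**30,
        "gib_billed": int(q.get("totalBytesBilled", "0")) / 2**30,
        "slot_seconds": int(q.get("totalSlotMs", "0")) / 1000,
        "cache_hit": q.get("cacheHit", False),  # already a JSON boolean
    }


# Made-up values, for illustration only.
sample_job = {"statistics": {"query": {
    "totalBytesProcessed": "2147483648",
    "totalBytesBilled": "2147483648",
    "totalSlotMs": "4500",
    "cacheHit": False,
}}}
summary = summarize(sample_job)
```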

## Query job configuration

The `configuration.query` object on `jobs.insert`:

```json
{
  "configuration": {
    "query": {
      "query": "SELECT ...",
      "useLegacySql": false,
      "parameterMode": "NAMED",
      "queryParameters": [
        {"name": "x", "parameterType": {"type": "INT64"}, "parameterValue": {"value": "42"}}
      ],
      "destinationTable": {"projectId": "p", "datasetId": "d", "tableId": "t"},
      "createDisposition": "CREATE_IF_NEEDED",
      "writeDisposition": "WRITE_TRUNCATE",
      "priority": "INTERACTIVE",
      "allowLargeResults": false,
      "maximumBytesBilled": "1000000000",
      "defaultDataset": {"projectId": "p", "datasetId": "d"}
    },
    "dryRun": false,
    "labels": {"team": "data"},
    "jobTimeoutMs": "600000"
  }
}
```

- `createDisposition`: `CREATE_IF_NEEDED` (default) or `CREATE_NEVER`.
- `writeDisposition`: `WRITE_EMPTY` (default — fails if destination has data), `WRITE_TRUNCATE`,
  `WRITE_APPEND`.
- `priority`: `INTERACTIVE` (default, counts against concurrent-query limit) or `BATCH` (queued, no
  concurrency limit, may wait).
- `maximumBytesBilled`: hard cap — job fails rather than exceed it. A cheap guardrail.
- Array/struct parameters use `parameterType.arrayType` / `parameterType.structTypes` and
  `parameterValue.arrayValues` / `parameterValue.structValues`.
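
The array and struct parameter shapes are easy to get wrong by hand: `structTypes` is an ordered list, while `structValues` is a map keyed by field name. A sketch that builds both, assuming hypothetical helpers `array_param` / `struct_param`, hypothetical table and column names, and non-NULL string or integer values only.

```python
def array_param(name, element_type, values):
    """Hypothetical helper: a named ARRAY parameter of scalar elements."""
    return {
        "name": name,
        "parameterType": {"type": "ARRAY", "arrayType": {"type": element_type}},
        # Scalar values are sent as strings.
        "parameterValue": {"arrayValues": [{"value": str(v)} for v in values]},
    }


def struct_param(name, members):
    """Hypothetical helper: members is a list of (field, type, value) tuples."""
    return {
        "name": name,
        "parameterType": {
            "type": "STRUCT",
            "structTypes": [{"name": f, "type": {"type": t}} for f, t, _ in members],
        },
        "parameterValue": {"structValues": {f: {"value": str(v)} for f, _, v in members}},
    }


# Table d.t and columns id / region are hypothetical.
query_config = {
    "query": "SELECT * FROM d.t WHERE id IN UNNEST(@ids) AND region = @opts.region",
    "useLegacySql": False,
    "parameterMode": "NAMED",
    "queryParameters": [
        array_param("ids", "INT64", [1, 2, 3]),
        struct_param("opts", [("region", "STRING", "emea")]),
    ],
}
```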

## Other job types (load / extract / copy)

Set exactly one of `configuration.query`, `.load`, `.extract`, `.copy`:

- **`load`** — Ingest from GCS → table. Key fields: `sourceUris:["gs://..."]`, `destinationTable`, `sourceFormat` (`CSV`/`NEWLINE_DELIMITED_JSON`/`PARQUET`/`AVRO`/`ORC`), `schema`, `autodetect`, `writeDisposition`, `skipLeadingRows`, `fieldDelimiter`.
- **`extract`** — Export table → GCS. Key fields: `sourceTable`, `destinationUris:["gs://bucket/prefix-*.csv"]`, `destinationFormat`, `compression` (`GZIP`/`NONE`). Use `*` in the URI for sharded output.
- **`copy`** — Table → table. Key fields: `sourceTable` or `sourceTables[]`, `destinationTable`, `writeDisposition`, `operationType` (`COPY`/`SNAPSHOT`/`RESTORE`/`CLONE`).
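
A sketch of `jobs.insert` bodies for a load and a sharded extract, with a client-side check of the "exactly one" rule. The `job_body` helper, the bucket `my-bucket`, and the `p.d.t` table reference are assumptions for illustration.

```python
JOB_TYPES = ("query", "load", "extract", "copy")


def job_body(**configuration):
    """Hypothetical helper: wrap a configuration, requiring exactly one job type."""
    kinds = [k for k in JOB_TYPES if k in configuration]
    if len(kinds) != 1:
        raise ValueError(f"expected exactly one of {JOB_TYPES}, got {kinds}")
    return {"configuration": configuration}


table = {"projectId": "p", "datasetId": "d", "tableId": "t"}  # hypothetical table

# CSV load: skip the header row and let the service infer the schema.
load_job = job_body(load={
    "sourceUris": ["gs://my-bucket/in/*.csv"],  # hypothetical bucket
    "destinationTable": table,
    "sourceFormat": "CSV",
    "skipLeadingRows": 1,
    "autodetect": True,
    "writeDisposition": "WRITE_APPEND",
})

# Extract: the * lets the output be split across several files.
extract_job = job_body(extract={
    "sourceTable": table,
    "destinationUris": ["gs://my-bucket/out/t-*.csv.gz"],
    "destinationFormat": "CSV",
    "compression": "GZIP",
})
```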

## Datasets

- **`GET /projects/{p}/datasets`** — List. Params: `all` (include hidden), `filter` (`labels.key:value`), `maxResults`, `pageToken`.
- **`GET /projects/{p}/datasets/{d}`** — One dataset: `location`, `defaultTableExpirationMs`, `access[]` (ACLs), `labels`.
- **`POST /projects/{p}/datasets`** — Create. Body: `{"datasetReference":{"projectId","datasetId"},"location":"US","description","defaultTableExpirationMs","labels"}`.
- **`PATCH /projects/{p}/datasets/{d}`** — Partial update. Send only the fields you change.
- **`PUT /projects/{p}/datasets/{d}`** — Full replace.
- **`DELETE /projects/{p}/datasets/{d}`** — Delete. Param: `deleteContents=true` to drop tables too.
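
A sketch of two details from the list above: encoding a label filter, and sending only changed fields in a `PATCH`. The `patch_body` helper, project `p`, and all field values are hypothetical, and the diff compares top-level fields only.

```python
from urllib.parse import urlencode

BASE = "https://bigquery.googleapis.com/bigquery/v2"


def patch_body(current, desired):
    """Hypothetical helper: keep only top-level fields whose value differs."""
    return {k: v for k, v in desired.items() if current.get(k) != v}


# List datasets labelled team=data (hypothetical label); urlencode escapes the colon.
list_url = f"{BASE}/projects/p/datasets?" + urlencode({"filter": "labels.team:data"})

# Made-up current and desired state for one dataset.
current = {"description": "raw events", "defaultTableExpirationMs": "86400000"}
desired = {"description": "raw events", "defaultTableExpirationMs": "604800000"}
body = patch_body(current, desired)
```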

## Tables

- **`GET /projects/{p}/datasets/{d}/tables`** — List. Params: `maxResults`, `pageToken`. Returns lightweight summaries.
- **`GET /projects/{p}/datasets/{d}/tables/{t}`** — Full metadata: `schema`, `numRows`, `numBytes`, `timePartitioning`, `rangePartitioning`, `clustering`, `type`, `view.query`, `materializedView.query`, `externalDataConfiguration`. Param: `selectedFields` to trim the response.
- **`POST /projects/{p}/datasets/{d}/tables`** — Create. Body: `{"tableReference":{...},"schema":{"fields":[...]},"timePartitioning":{"type":"DAY","field":"ts"},"clustering":{"fields":["a","b"]}}`. For a view, set `"view":{"query":"...","useLegacySql":false}` instead of `schema`.
- **`PATCH /projects/{p}/datasets/{d}/tables/{t}`** — Partial update (e.g., add columns by sending a superset schema).
- **`PUT /projects/{p}/datasets/{d}/tables/{t}`** — Full replace.
- **`DELETE /projects/{p}/datasets/{d}/tables/{t}`** — Delete.
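
Adding columns is a read-modify-write: fetch the table, append to its existing fields, and `PATCH` the full list back. Added columns must be `NULLABLE` or `REPEATED`. A minimal sketch, assuming a hypothetical `add_columns` helper and made-up column names.

```python
import copy


def add_columns(table, new_fields):
    """Hypothetical helper: build a PATCH body whose schema is a superset."""
    fields = copy.deepcopy(table["schema"]["fields"])  # leave the input untouched
    seen = {f["name"].lower() for f in fields}  # column names are case-insensitive
    for field in new_fields:
        if field["name"].lower() in seen:
            raise ValueError(f"column already exists: {field['name']}")
        if field.get("mode") == "REQUIRED":
            raise ValueError("a column added to an existing table cannot be REQUIRED")
        seen.add(field["name"].lower())
        fields.append(field)
    return {"schema": {"fields": fields}}


# Stand-in for a tables.get response (hypothetical columns).
table = {"schema": {"fields": [{"name": "ts", "type": "TIMESTAMP", "mode": "REQUIRED"}]}}
patch = add_columns(table, [{"name": "note", "type": "STRING", "mode": "NULLABLE"}])
```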

Schema field:
`{"name","type","mode":"NULLABLE"|"REQUIRED"|"REPEATED","description","fields":[...]}`. `type` is
one of `STRING`, `INT64`, `FLOAT64`, `NUMERIC`, `BIGNUMERIC`, `BOOL`, `BYTES`, `DATE`, `DATETIME`,
`TIME`, `TIMESTAMP`, `GEOGRAPHY`, `JSON`, `RANGE`, `RECORD` (struct — has nested `fields`). Array =
any type with `mode: "REPEATED"`.
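
To show how `RECORD` and `REPEATED` compose, this sketch renders a schema field as its GoogleSQL type. The `sql_type` helper and the sample columns are hypothetical, it maps the legacy names (`INTEGER`, `FLOAT`, `BOOLEAN`) that responses may use, and it does not handle `RANGE` element types.

```python
ALIASES = {"INTEGER": "INT64", "FLOAT": "FLOAT64", "BOOLEAN": "BOOL"}


def sql_type(field):
    """Hypothetical helper: render one schema field as a GoogleSQL type string."""
    if field["type"] in ("RECORD", "STRUCT"):
        # Recurse into the nested fields of a struct.
        inner = ", ".join(f"{f['name']} {sql_type(f)}" for f in field["fields"])
        base = f"STRUCT<{inner}>"
    else:
        base = ALIASES.get(field["type"], field["type"])
    # REPEATED wraps whatever the base type is in an array.
    return f"ARRAY<{base}>" if field.get("mode") == "REPEATED" else base


# Hypothetical repeated record column.
items = {"name": "items", "type": "RECORD", "mode": "REPEATED", "fields": [
    {"name": "sku", "type": "STRING"},
    {"name": "qty", "type": "INTEGER"},
]}
print(sql_type(items))  # ARRAY<STRUCT<sku STRING, qty INT64>>
```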

## Table data

- **`GET /projects/{p}/datasets/{d}/tables/{t}/data`** — `tabledata.list`, read rows in storage order, no query cost. Params: `maxResults`, `pageToken`, `startIndex`, `selectedFields`. Uses `pageToken` OR `startIndex`, not both.
- **`POST /projects/{p}/datasets/{d}/tables/{t}/insertAll`** — Streaming insert. Body: `{"rows":[{"insertId":"dedupe-key","json":{"col":"val"}}]}`. Returns per-row `insertErrors`. Not transactional.
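
Both endpoints need a little client logic: `tabledata.list` is followed page by page via `pageToken`, and `insertAll` can return HTTP 200 while still listing rejected rows in `insertErrors`. A minimal sketch, assuming a hypothetical `fetch` callable that performs the `GET` and returns parsed JSON; the helper names and canned payloads are made up.

```python
def read_all(fetch, max_results=1000):
    """Hypothetical helper: yield rows from every tabledata.list page."""
    params = {"maxResults": max_results}
    while True:
        page = fetch(params)
        yield from page.get("rows", [])
        token = page.get("pageToken")
        if not token:  # no token means this was the last page
            return
        params = {"maxResults": max_results, "pageToken": token}


def failed_rows(body, response):
    """Hypothetical helper: map insertErrors[].index back to the submitted rows."""
    return [body["rows"][int(e["index"])] for e in response.get("insertErrors", [])]


# Canned pages keyed by the incoming pageToken (None for the first request).
pages = {
    None: {"rows": [{"f": [{"v": "1"}]}], "pageToken": "t1"},
    "t1": {"rows": [{"f": [{"v": "2"}]}]},
}
rows = list(read_all(lambda params: pages[params.get("pageToken")]))

body = {"rows": [
    {"insertId": "a", "json": {"col": "ok"}},
    {"insertId": "b", "json": {"nope": "x"}},
]}
rejected = failed_rows(body, {"insertErrors": [{"index": 1, "errors": []}]})
```

Keeping the original `insertId` on a resent row preserves best-effort deduplication.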

## Routines, models, policies

- **`GET/POST /projects/{p}/datasets/{d}/routines`** — UDFs and stored procedures.
- **`GET/PUT/DELETE /projects/{p}/datasets/{d}/routines/{r}`** — One routine.
- **`GET /projects/{p}/datasets/{d}/models`** — BQML models.
- **`GET/PATCH/DELETE /projects/{p}/datasets/{d}/models/{m}`** — One model.
- **`GET /projects/{p}/datasets/{d}/tables/{t}/rowAccessPolicies`** — Row-level security policies.

---

## Cross-cutting notes

**Billing project vs. data project.** The project in the URL (`/projects/{p}/jobs`) is the *billing*
project — it pays for the query and needs `bigquery.jobs.create`. The data can live in a different
project, referenced via fully-qualified table names in the SQL. `403 accessDenied` often means you
have permission on one but not the other.
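
A sketch of that split: the billing project goes in the URL, the data project goes in the SQL. The `cross_project_count` helper and all project, dataset, and table names are hypothetical.

```python
BASE = "https://bigquery.googleapis.com/bigquery/v2"


def cross_project_count(billing_project, data_project, dataset, table):
    """Hypothetical helper: return (url, body) for a jobs.query row count."""
    url = f"{BASE}/projects/{billing_project}/queries"  # this project pays
    # Identifiers cannot be query parameters, so these inputs must be trusted.
    sql = f"SELECT COUNT(*) AS n FROM `{data_project}.{dataset}.{table}`"
    return url, {"query": sql, "useLegacySql": False}


# Hypothetical names.
url, body = cross_project_count("billing-proj", "data-proj", "sales", "orders")
```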

**Location pinning.** Jobs run in the location of the data they touch. Once a job exists, every
`jobs.get` / `getQueryResults` / `jobs.cancel` call must pass the same `?location=`. Missing or
wrong location returns `404 notFound`, which is misleading.
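
One way to avoid the mismatch is to derive every follow-up URL from the `jobReference` the service returns. A minimal sketch, assuming a hypothetical `follow_up_urls` helper and a made-up job reference.

```python
from urllib.parse import urlencode

BASE = "https://bigquery.googleapis.com/bigquery/v2"


def follow_up_urls(ref):
    """Hypothetical helper: build location-pinned URLs from a jobReference."""
    root = f"{BASE}/projects/{ref['projectId']}"
    # Reuse the location from the response instead of hard-coding one.
    query = "?" + urlencode({"location": ref["location"]})
    return {
        "get": f"{root}/jobs/{ref['jobId']}{query}",
        "results": f"{root}/queries/{ref['jobId']}{query}",
        "cancel": f"{root}/jobs/{ref['jobId']}/cancel{query}",
    }


# Made-up jobReference.
urls = follow_up_urls({"projectId": "p", "jobId": "job_1", "location": "europe-west2"})
```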

**Cell encoding.** Every row value is a string inside `{"v": "..."}` regardless of column type —
`INT64` is `"42"`, `BOOL` is `"true"`, `TIMESTAMP` is a float seconds-since-epoch string like
`"1.7234567e9"`, repeated fields are `{"v": [{"v": ...}]}`, and structs nest as
`{"v": {"f": [...]}}`. Parse with the schema, not by eyeballing.
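
A sketch of a schema-driven decoder for that encoding. The function names and sample row are hypothetical, legacy type names are accepted alongside the standard ones, and any type not listed is left as a string.

```python
from datetime import datetime, timezone
from decimal import Decimal

SCALARS = {
    "INT64": int, "INTEGER": int,
    "FLOAT64": float, "FLOAT": float,
    "NUMERIC": Decimal, "BIGNUMERIC": Decimal,
    "BOOL": lambda s: s == "true", "BOOLEAN": lambda s: s == "true",
    # Going through float can lose sub-second precision.
    "TIMESTAMP": lambda s: datetime.fromtimestamp(float(s), tz=timezone.utc),
}


def decode_value(field, v):
    """Decode one non-repeated value: NULL, struct, or scalar."""
    if v is None:
        return None
    if field["type"] in ("RECORD", "STRUCT"):
        return decode_row(field["fields"], v)  # a struct has the same shape as a row
    return SCALARS.get(field["type"], str)(v)


def decode_cell(field, cell):
    """Decode a {"v": ...} cell, unwrapping repeated fields."""
    if field.get("mode") == "REPEATED":
        return [decode_value(field, item["v"]) for item in cell["v"] or []]
    return decode_value(field, cell["v"])


def decode_row(fields, row):
    """Pair schema fields with cells by position."""
    return {f["name"]: decode_cell(f, c) for f, c in zip(fields, row["f"])}


# Hypothetical schema and row.
fields = [
    {"name": "n", "type": "INTEGER"},
    {"name": "ts", "type": "TIMESTAMP"},
    {"name": "tags", "type": "STRING", "mode": "REPEATED"},
    {"name": "who", "type": "RECORD", "fields": [{"name": "ok", "type": "BOOLEAN"}]},
]
row = {"f": [
    {"v": "42"},
    {"v": "1.7234567e9"},
    {"v": [{"v": "a"}, {"v": "b"}]},
    {"v": {"f": [{"v": "true"}]}},
]}
decoded = decode_row(fields, row)
```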

**Destructive operations.** Dataset/table/routine/model `DELETE` and `WRITE_TRUNCATE` are
irreversible — confirm the fully-qualified target (and prefer a `dryRun` or `SELECT` first) before
issuing them.
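
One possible client-side guard, sketched under assumptions: the helpers `as_dry_run` and `confirm_target` are hypothetical, as is the `p.d.t` destination. The first produces a validate-only copy of a query job; the second refuses to continue unless the caller repeats the exact target.

```python
import copy


def as_dry_run(body):
    """Hypothetical helper: copy a jobs.insert body with dryRun switched on."""
    preview = copy.deepcopy(body)  # the real body stays unchanged
    preview["configuration"]["dryRun"] = True
    return preview


def confirm_target(ref, typed):
    """Hypothetical helper: require the typed name to match the table reference."""
    target = "{projectId}.{datasetId}.{tableId}".format(**ref)
    if typed != target:
        raise ValueError(f"refusing to touch {target}: confirmation was {typed!r}")
    return target


body = {"configuration": {"query": {
    "query": "SELECT 1 AS x",
    "useLegacySql": False,
    "destinationTable": {"projectId": "p", "datasetId": "d", "tableId": "t"},
    "writeDisposition": "WRITE_TRUNCATE",
}}}
preview = as_dry_run(body)
target = confirm_target(body["configuration"]["query"]["destinationTable"], "p.d.t")
```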

**Idempotency.** `jobs.insert` is idempotent *if you supply `jobReference.jobId`* — retrying with
the same ID returns the existing job instead of creating a duplicate. `jobs.query` and `insertAll`
are not idempotent; `insertAll` supports per-row `insertId` for best-effort dedup.

**`jobs.query` vs `jobs.insert`.** See `../SKILL.md` (intro and the Core operations section) for
when to use each.
